# Model Builder — managed-agent template

## Overview

Builds DCF, LBO, 3-statement, and comps models as a file artifact. This directory is the Managed Agent cookbook for `POST /v1/agents`; it shares its source with the [`model-builder`](../../plugins/agent-plugins/model-builder) Cowork plugin.

## Deploy

```bash
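# Anthropic API key
export ANTHROPIC_API_KEY=sk-ant-...
# MCP endpoints for the CapIQ and Daloopa connectors
export CAPIQ_MCP_URL=... DALOOPA_MCP_URL=...
# Run from this directory: the script path is relative to it
../../scripts/deploy-managed-agent.sh model-builder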
```
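
A small preflight check can catch a forgotten `export` before deploying. This is a minimal sketch: `check_env` is a hypothetical helper (not part of the repo), and it assumes a value ending in `...` is an unreplaced placeholder.

```bash
# Hypothetical helper: report each named variable that is unset, empty,
# or still ends in the "..." placeholder (assumption). Returns 1 if any do.
check_env() {
  rc=0
  for name in "$@"; do
    # printenv sees only exported variables, the ones a child script inherits.
    value=$(printenv "$name" || true)
    case "$value" in
      "" | *...) echo "missing: $name"; rc=1 ;;
    esac
  done
  return "$rc"
}
```

Chaining it with `&&` skips the deploy when something is missing: `check_env ANTHROPIC_API_KEY CAPIQ_MCP_URL DALOOPA_MCP_URL && ../../scripts/deploy-managed-agent.sh model-builder`.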

## Steering events

See [`steering-examples.json`](./steering-examples.json).

## Security & handoffs

The work is split by task across three leaf workers. Inputs come from trusted MCPs, so the split exists to isolate the artifact and to re-verify it. Exactly one worker holds `Write`:

| Leaf | Tools | Connectors |
|---|---|---|
| `data-puller` | `Read`, `Grep` | CapIQ, Daloopa (read-only) |
| **`builder`** (Write-holder) | `Read`, `Write`, `Edit`, `Bash` (sandboxed) | None |
| `auditor` | `Read`, `Grep` | None |
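
The single-`Write` rule can be checked mechanically. In this sketch the leaf and tool names come from the table, while the `leaf:tools` roster format and the `write_holders` helper are hypothetical, not the cookbook's actual config.

```bash
# Hypothetical roster format: one "leaf:comma-separated-tools" line per worker.
roster='data-puller:Read,Grep
builder:Read,Write,Edit,Bash
auditor:Read,Grep'

# Hypothetical helper: read a roster on stdin, print each leaf that holds Write.
write_holders() {
  awk -F: '{
    n = split($2, tools, ",")
    for (i = 1; i <= n; i++) if (tools[i] == "Write") print $1
  }'
}

# The rule holds only when builder is the sole line of output.
holders=$(printf '%s\n' "$roster" | write_holders)
if [ "$holders" = "builder" ]; then
  echo "ok: builder is the only Write-holder"
else
  echo "unexpected Write-holders: $holders" >&2
fi
```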

`auditor` re-checks ties and balances after `builder` writes `./out/model.xlsx`.
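
To illustrate what such checks can look like, the sketch below tests two common ones per period: assets equal liabilities plus equity (balance), and balance-sheet cash equals ending cash on the cash flow statement (tie). The CSV layout, the `check_model` helper, the tolerance, and the numbers are all hypothetical. It is not the code `auditor` runs, since that leaf has only `Read` and `Grep`.

```bash
# Hypothetical helper. Assumed CSV on stdin, with a header row:
#   period,assets,liabilities,equity,bs_cash,cf_end_cash
# Prints one line per failed check and exits 1 if any check fails.
check_model() {
  awk -F, -v tol="${1:-0.01}" '
    function abs(x) { return (x < 0) ? -x : x }
    NR == 1 { next }  # skip the header row
    {
      gap = abs($2 - ($3 + $4))  # balance: assets vs liabilities + equity
      if (gap > tol + 0) { printf "%s balance off by %.2f\n", $1, gap; bad = 1 }
      gap = abs($5 - $6)         # tie: balance-sheet cash vs cash flow ending cash
      if (gap > tol + 0) { printf "%s cash tie off by %.2f\n", $1, gap; bad = 1 }
    }
    END { exit bad + 0 }'
}

# Placeholder numbers: Y1 passes both checks, Y2 does not balance.
printf '%s\n' \
  'period,assets,liabilities,equity,bs_cash,cf_end_cash' \
  'Y1,100,60,40,10,10' \
  'Y2,120,70,45,12,12' | check_model || echo "model needs rework"
# prints "Y2 balance off by 5.00", then "model needs rework"
```

Comparing against a tolerance rather than testing for exact equality keeps rounding differences from being reported as failures.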

**Handoff:** when `earnings-reviewer` or `pitch-agent` invokes this agent, `scripts/orchestrate.py` routes the caller's `handoff_request` here.
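
One way to picture that routing is as an allowlist of targets: `scripts/orchestrate.py` hard-allowlists targets and schema-validates payloads. This is only a sketch of the target check: `route_handoff` is hypothetical, and it takes a target name that has already been extracted from the `handoff_request`.

```bash
# Hypothetical helper: route_handoff <target>
# Prints the target if it is listed; rejects any other target.
route_handoff() {
  case "$1" in
    model-builder)
      echo "$1" ;;
    *)
      echo "no route: $1" >&2
      return 1 ;;
  esac
}

route_handoff model-builder   # prints "model-builder"
```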
